# Sentry × Claude Managed Agents: fix production errors with a pull request

A new error lands in [Sentry](https://sentry.io/). A [Managed Agents](https://platform.claude.com/docs/en/managed-agents/overview) session reads the stack trace and [Seer](https://docs.sentry.io/product/ai-in-sentry/seer/)'s root cause analysis through the [Sentry MCP server](https://mcp.sentry.dev/), reproduces the bug with a failing test in a clone of your repository, fixes it, and opens a pull request that says `Fixes SHOP-1A`. You review and merge. Sentry resolves the issue when a release contains the merge commit.

The host is about 600 lines of TypeScript: a webhook route, one `sessions.create` per issue, a loop that answers the agent's one custom tool, and a Sentry OAuth login helper. It stores nothing: a session's metadata says which issue it is for, and its event log says how far the fix got. Webhook retries don't start a second fix, and a host that restarts mid-fix picks the session back up the next time Sentry delivers the issue or you run `npm run fix` for it.
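
A minimal sketch of how a stateless host could make that decision from the session list alone. `SessionSummary`, its `finished` field, and `nextAction` are hypothetical names, not the SDK's types or the code in `src/fixer.ts`:

```typescript
// Hypothetical summary of a remote session (not the SDK's type).
type SessionSummary = {
  id: string;
  metadata: { sentry_short_id: string }; // the Sentry short ID, used as the dedupe key
  finished: boolean; // derived from the session's event log
};

type Action =
  | { kind: "start" }
  | { kind: "resume"; sessionId: string }
  | { kind: "skip" };

// `following` holds the IDs of sessions this process is already driving.
// It is empty after a restart, which is what turns a delivery into a resume.
function nextAction(
  shortId: string,
  sessions: SessionSummary[],
  following: Set<string>,
): Action {
  const existing = sessions.find((s) => s.metadata.sentry_short_id === shortId);
  if (!existing) return { kind: "start" };
  if (existing.finished || following.has(existing.id)) return { kind: "skip" };
  return { kind: "resume", sessionId: existing.id };
}
```

Two deliveries that land between listing and creating would both see `start`, so a real host would likely also hold an in-process lock per short ID.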

`demo-app/` is a small Express checkout service with a real bug to try it on: any cart without a coupon code returns a 500.

## Quickstart

Needs:

- [Claude Code](https://docs.claude.com/en/docs/claude-code), for the guided setup
- Node 22.9 or later
- The [`ant` CLI](https://platform.claude.com/docs/en/cli-sdks-libraries/cli/quickstart) 1.34 or later (`brew install anthropics/tap/ant`), `jq`, and Anthropic auth: `ant auth login` once, or an API key from [platform.claude.com](https://platform.claude.com/)
- A Sentry organization. Seer is a paid add-on. Without it the agent works from the stack trace alone and says so in the pull request.
- A GitHub repository whose default branch has a [ruleset](https://docs.github.com/en/repositories/configuring-branches-and-merges-in-your-repository/managing-rulesets/about-rulesets) that requires a pull request, and a [fine-grained token](https://github.com/settings/personal-access-tokens) for that one repository with Contents and Pull requests set to read and write. Leave the token's Workflows permission off.

```bash
cd managed-agents/sentry-autofix
./start.sh
```

`start.sh` installs or updates [Sentry's Agent Plugin for Claude Code](https://docs.sentry.io/ai/agent-plugin/) at project scope (`.claude/settings.json` records it), then starts Claude with the walkthrough in [`CLAUDE.md`](CLAUDE.md). The plugin gives the setup conversation an authenticated Sentry MCP connection. Claude lists your organizations and projects for you to choose from, and later finds the demo issue's short ID.

You authorize Sentry twice, because two clients hold separate credentials:

1. **The plugin.** If Claude reports the plugin's `sentry` server as unauthenticated, run `/mcp` inside Claude Code and sign in. Claude Code owns that OAuth session and doesn't share it.
2. **The vault.** Sessions that a webhook starts need their own credential. `./agents/setup.sh` runs `npm run sentry-login`, which prints a URL, obtains a grant with PKCE, and writes the access and refresh tokens to an Anthropic vault. No Sentry token goes into `.env`, a command-line argument, or the agent prompt.
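
The PKCE part of the vault login can be sketched as follows, assuming the `S256` method from RFC 7636. The function names are hypothetical, not the ones in `src/sentry-login.ts`:

```typescript
import { createHash, randomBytes } from "node:crypto";

// Assumes the S256 method: challenge = base64url(SHA-256(verifier)).
function challengeFor(verifier: string): string {
  return createHash("sha256").update(verifier).digest("base64url");
}

// Hypothetical helper. 32 random bytes encode to a 43-character verifier,
// the minimum length RFC 7636 allows.
function createPkcePair(): { verifier: string; challenge: string } {
  const verifier = randomBytes(32).toString("base64url");
  return { verifier, challenge: challengeFor(verifier) };
}
```

The challenge goes in the printed authorization URL and the verifier goes only in the token request, so an intercepted authorization code can't be exchanged without the verifier.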

On Sentry's approval screen for the vault authorization, leave only **Inspect Issues & Events** and **Seer** checked. `sentry-login` requests three of the five scopes the server offers (`org:read`, `project:write`, `event:write`) and refuses to store a token that reports any other scope. Separately, the agent allowlists five MCP tools: `get_sentry_resource`, `find_organizations`, `search_issues`, `search_events`, and `analyze_issue_with_seer`.
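
A minimal sketch of that scope check, assuming the token response reports its scopes as a space-separated string, as OAuth 2.0 specifies. Both function names are hypothetical:

```typescript
// The three scopes `sentry-login` requests.
const ALLOWED_SCOPES = new Set(["org:read", "project:write", "event:write"]);

// Assumes the OAuth 2.0 format: scopes separated by whitespace.
function unexpectedScopes(reported: string): string[] {
  return reported
    .split(/\s+/)
    .filter((scope) => scope !== "" && !ALLOWED_SCOPES.has(scope));
}

// Hypothetical guard, called before anything is written to the vault.
function assertStorable(reported: string): void {
  const extra = unexpectedScopes(reported);
  if (extra.length > 0) {
    throw new Error(`refusing to store token with scopes: ${extra.join(", ")}`);
  }
}
```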

### By hand

```bash
ant auth login            # or put ANTHROPIC_API_KEY in .env (cp .env.example .env)
npm install
./agents/setup.sh         # `ant apply` creates the agent, environment, and vault, then `npm run sentry-login` stores the OAuth credential
$EDITOR .env              # GITHUB_REPO_URL, GITHUB_TOKEN, SENTRY_CLIENT_SECRET
npm run fix -- SHOP-1A    # fix one issue by its Sentry short ID, no webhook needed
npm run dev               # or listen on http://localhost:3000/webhooks/sentry for new issues
```

For webhooks, [create an internal integration](https://docs.sentry.io/integrations/integration-platform/) in Sentry (Settings > Developer Settings), subscribe it to the `issue` resource, and set its webhook URL to a tunnel that points at port 3000. Sentry [signs each delivery](https://docs.sentry.io/integrations/integration-platform/webhooks/) with the integration's Client Secret, so copy that to `SENTRY_CLIENT_SECRET`. [`CLAUDE.md`](CLAUDE.md) has the full walkthrough, including publishing `demo-app/` to a repository of your own and connecting it to Sentry.
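
A minimal sketch of the signature check, assuming Sentry sends a hex-encoded HMAC-SHA256 of the request body in the `Sentry-Hook-Signature` header. `verifySignature` is a hypothetical name; the quickstart's own check lives in `src/sentry.ts`:

```typescript
import { createHmac, timingSafeEqual } from "node:crypto";

// Hypothetical helper. Assumes `signature` is the hex HMAC-SHA256 from the
// Sentry-Hook-Signature header and `secret` is SENTRY_CLIENT_SECRET.
function verifySignature(
  body: string,
  signature: string | undefined,
  secret: string,
): boolean {
  if (!signature) return false;
  const digest = createHmac("sha256", secret).update(body, "utf8").digest("hex");
  const expected = Buffer.from(digest);
  const received = Buffer.from(signature);
  // timingSafeEqual throws on unequal lengths, so compare lengths first.
  return expected.length === received.length && timingSafeEqual(expected, received);
}
```

The constant-time comparison keeps response timing from revealing how much of a guessed signature was correct.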

To change the agent (model, prompt, tools), edit [`agents/issue-fixer/agent.yaml`](agents/issue-fixer/agent.yaml) and re-run `./agents/setup.sh`. [`ant apply`](https://platform.claude.com/docs/en/cli-sdks-libraries/cli/apply) updates what changed and records the IDs in `claude-lock.json`, which the app reads. A re-run keeps the Sentry credential the vault already has. The lockfile is ignored here because its IDs belong to your organization. In your own project, commit it so teammates and CI update the same resources.

## The pull request is the checkpoint

Nobody watches a session that a webhook started at 3am, so the agent's shell runs without per-command approval. The sandbox also reads error text, and anyone who can send your service a request can write that text. Four things bound what an injected instruction could do:

- **A ruleset on the base branch.** The sandbox can push, so the server checks at startup that an active ruleset requires a pull request for `GITHUB_BASE_BRANCH`, and exits if none does. Without it, `git push origin HEAD:main` would skip your review, and Sentry would resolve the issue on the next release. A classic branch protection rule is not accepted: it exempts repository admins by default, and your token is usually an admin's.
- **The host opens the pull request.** `open_pull_request` is a custom tool that this server answers with its own GitHub token. The repository, the base branch, and the `Fixes` line come from the server's config and the webhook. The host checks the agent's text the way Sentry's and GitHub's own parsers read it. It defuses a title or body that would close another issue (`Closes #12`, or `Fix the crash` with `BILLING-7` a few words later) and refuses a branch whose commit messages would do the same. It also refuses a branch that changes anything under `.github/`, because a workflow file added on a pushed branch can run in GitHub Actions before anyone reviews it. Once the pull request is open, the host replaces the session's repository token, so the session can't push again. As a backstop, it inspects the branch once more when the session ends and closes the pull request if later commits fail these checks or the branch can't be read.
- **Credentials stay outside the sandbox.** A git proxy injects the GitHub token and the MCP proxy injects the Sentry tokens. Code in the session can use both and read neither.
- **No route out.** The environment denies egress except GitHub, package registries, and the Sentry MCP server. The web tools are off. Of Sentry's tools, only the ones that read (plus Seer) are enabled, so the agent can't resolve or reassign issues itself.
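
The ruleset and branch checks can be sketched as pure functions. This assumes rules shaped like GitHub's `GET /repos/{owner}/{repo}/rules/branches/{branch}` response, where each rule has a `type`. The function names are hypothetical, and the regular expressions are a rough stand-in for Sentry's and GitHub's parsers, not a copy of them:

```typescript
// Assumed minimal shape of one entry in GitHub's branch rules response.
type Rule = { type: string };

function requiresPullRequest(rules: Rule[]): boolean {
  return rules.some((rule) => rule.type === "pull_request");
}

// Approximations: a closing keyword, then `#12` or an uppercase short ID
// anywhere later on the same line.
const KEYWORD = /\b(?:close[sd]?|fix(?:e[sd])?|resolve[sd]?)\b/i;
const REFERENCE = /#\d+|\b[A-Z][A-Z0-9_]*(?:-[A-Z0-9]+)+\b/g;

function otherIssuesClosed(text: string, ownIssue: string): string[] {
  const found: string[] = [];
  for (const line of text.split("\n")) {
    const keyword = KEYWORD.exec(line);
    if (!keyword) continue;
    found.push(...(line.slice(keyword.index).match(REFERENCE) ?? []));
  }
  return found.filter((ref) => ref !== ownIssue);
}

// Hypothetical gate: an empty result means the branch may become a pull request.
function refusalReasons(
  changedPaths: string[],
  commitMessages: string[],
  ownIssue: string,
): string[] {
  const paths = changedPaths
    .filter((path) => path.startsWith(".github/"))
    .map((path) => `changes ${path}`);
  const refs = commitMessages
    .flatMap((message) => otherIssuesClosed(message, ownIssue))
    .map((ref) => `would close ${ref}`);
  return [...paths, ...refs];
}
```

These patterns over-match (`Fix UTF-8 handling` is flagged) and miss lowercase IDs and full issue URLs, so treat them as the shape of the check only.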

Each session also has a hard spend cap (`AUTOFIX_MAX_USD`, default $10 at list prices), and a session that reaches it pauses. `AUTOFIX_MAX_ACTIVE` (default 3) limits how many fixes run at once. In a burst of new issues, those beyond the limit are logged and skipped instead of each starting a session with its own cap.
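
A minimal sketch of how the two limits combine, assuming the host tracks running fixes in an in-memory set. The helper names are hypothetical:

```typescript
// Hypothetical parser: falls back to the default on missing or invalid input.
function positiveNumber(raw: string | undefined, fallback: number): number {
  const value = Number(raw);
  return Number.isFinite(value) && value > 0 ? value : fallback;
}

const maxUsd = positiveNumber(process.env.AUTOFIX_MAX_USD, 10);
const maxActive = positiveNumber(process.env.AUTOFIX_MAX_ACTIVE, 3);

// Hypothetical gate. The caller removes the ID from `active` when the fix ends.
function tryAdmit(active: Set<string>, shortId: string, limit: number): boolean {
  if (active.size >= limit) {
    console.log(`skipping ${shortId}: ${active.size} fixes already running`);
    return false;
  }
  active.add(shortId);
  return true;
}

console.log(`running fixes can spend at most $${maxUsd * maxActive}`);
```

With the defaults, that ceiling is 3 × $10 = $30. It bounds the fixes running at one moment, not the total spent over a day.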

## Credential lifecycle and re-authentication

Anthropic refreshes the Sentry token for you. You sign in again only when the refresh fails.

The vault credential holds the Sentry MCP server's access token and refresh token. Before a session connects, Anthropic checks the access token. If it has expired, Anthropic exchanges the refresh token at the token endpoint recorded in the credential.
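
You never send this request yourself, but its standard shape helps when reading a failed validation. A minimal sketch of an OAuth 2.0 refresh grant (RFC 6749, section 6), assuming a public client that identifies itself with `client_id`. The `Credential` fields are hypothetical, not the vault's schema, and this is not Anthropic's implementation:

```typescript
// Hypothetical shape, not the vault's schema.
type Credential = {
  clientId: string;
  tokenEndpoint: string;
  refreshToken: string;
  expiresAt: number; // access token expiry, in epoch milliseconds
};

// Returns null while the access token is still valid. Otherwise returns the
// URL and form-encoded body of a refresh grant, to be sent as a POST.
function refreshRequest(
  credential: Credential,
  now: number,
): { url: string; body: string } | null {
  if (now < credential.expiresAt) return null;
  const body = new URLSearchParams({
    grant_type: "refresh_token",
    refresh_token: credential.refreshToken,
    client_id: credential.clientId, // assumes a public client with no secret
  });
  return { url: credential.tokenEndpoint, body: body.toString() };
}
```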

That exchange stops working when someone revokes the grant in Sentry, the Sentry session behind it lapses, or Sentry rejects the refresh token. The next session then fails with `mcp_authentication_failed_error`, and any webhook you have registered receives `vault_credential.refresh_failed`. `npm run sentry-login` archives the old credential and stores a new one:

```bash
npm run sentry-login
```

To check the credential at any time (the vault ID is in `claude-lock.json` under `./agents/issue-fixer/vault.yaml`):

```bash
ant beta:vaults:credentials list --vault-id <vault-id>      # find the credential ID
ant beta:vaults:credentials mcp-oauth-validate \
  --vault-id <vault-id> --credential-id <credential-id>
# status: valid | invalid | unknown, with the failing refresh or MCP step
```

`sentry-login` runs the same probe right after it stores the credential and prints `credential: validation status <status>`.

## Known limitations

### Organizations that enforce SSO or reject user-bound OAuth tokens

This quickstart can't read issues from an organization that rejects user-bound OAuth tokens, and signing in again doesn't help.

The vault presents every MCP credential, `mcp_oauth` and `static_bearer` alike, as `Authorization: Bearer <token>`. Neither type has a field for a different scheme. On Sentry's hosted MCP server, `Bearer` means a token minted by the server's own OAuth flow. That token is bound to the user who approved it and inherits that user's standing in the organization: SSO link, 2FA, membership. Organizations with enforced SSO or similar identity policies can reject such tokens on every API call.

Consent completes and the credential saves. The failure shows up later as one of:

- an `invalid` status from the probe that `sentry-login` runs
- `mcp_authentication_failed_error` on the session
- a 403 from Sentry inside the MCP tool results

Those organizations expect unattended automation to use an organization-issued token (an org auth token or an internal integration token), which isn't tied to a user's session. The hosted MCP server accepts those only as `Authorization: Sentry-Bearer <token>`. That scheme is a fixed property of `mcp.sentry.dev`, not something an organization configures, and the vault can't send it. The [Sentry triage quickstart](../sentry#known-limitations) has the same limitation and records the test that showed it.

The plugin in Claude Code is unaffected, because Claude Code holds that OAuth session itself. Sentry's REST API does accept `Bearer` for org auth tokens, so an agent can reach it from the sandbox with an `environment_variable` vault credential instead of MCP, once `sentry.io` is in the environment's `allowed_hosts`. That agent has no MCP tools, so no Seer. An earlier revision of the triage quickstart shows that pattern: `git show 97c825e:managed-agents/sentry/README.md`.
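
A minimal sketch of that REST fallback, assuming Sentry's endpoint for resolving a short ID and a token whose scopes allow reading issues. `SENTRY_AUTH_TOKEN` is an assumed variable name and both functions are hypothetical:

```typescript
// Hypothetical helper. Assumes Sentry's "resolve a short ID" endpoint.
function shortIdRequest(org: string, shortId: string, token: string) {
  const path = `${encodeURIComponent(org)}/shortids/${encodeURIComponent(shortId)}`;
  return {
    url: `https://sentry.io/api/0/organizations/${path}/`,
    // The REST API takes plain Bearer, not the MCP server's Sentry-Bearer.
    headers: { Authorization: `Bearer ${token}` },
  };
}

async function resolveShortId(org: string, shortId: string): Promise<unknown> {
  const token = process.env.SENTRY_AUTH_TOKEN; // assumed variable name
  if (!token) throw new Error("SENTRY_AUTH_TOKEN is not set");
  const { url, headers } = shortIdRequest(org, shortId, token);
  const response = await fetch(url, { headers });
  if (!response.ok) throw new Error(`Sentry returned ${response.status}`);
  return response.json();
}
```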

### MCP tool permissions after agent updates

A tool permission that drifts to `always_ask` parks the session: nobody is there to answer, so no pull request opens. After `ant apply` publishes a new agent version, check in the Managed Agents Console that the five Sentry MCP tools are still enabled with **always allow** and that the rest remain disabled.
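
The same check can be sketched in code. `ToolConfig` follows the entries in an `mcp_toolset`'s `configs` list, and `driftedTools` is a hypothetical helper:

```typescript
// One entry of the Sentry mcp_toolset's `configs` list.
type ToolConfig = {
  name: string;
  enabled: boolean;
  permission_policy: { type: "always_allow" | "always_ask" | "auto" };
};

const EXPECTED_TOOLS = [
  "get_sentry_resource",
  "find_organizations",
  "search_issues",
  "search_events",
  "analyze_issue_with_seer",
];

// Hypothetical audit: returns one message per tool that drifted.
function driftedTools(tools: ToolConfig[]): string[] {
  const problems: string[] = [];
  for (const name of EXPECTED_TOOLS) {
    const tool = tools.find((t) => t.name === name);
    if (!tool || !tool.enabled) problems.push(`${name} is not enabled`);
    else if (tool.permission_policy.type !== "always_allow") problems.push(`${name} is not set to always_allow`);
  }
  for (const tool of tools) {
    if (tool.enabled && !EXPECTED_TOOLS.includes(tool.name)) {
      problems.push(`${tool.name} should be disabled`);
    }
  }
  return problems;
}
```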

## Before you deploy

`GET /` lists the fixes this process has started, including the agent's summary of each, and has no auth. The server binds loopback by default for that reason. Expose only `/webhooks/sentry` through your tunnel or proxy, and keep `HOST` on `127.0.0.1` unless you put auth in front of the rest.
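
A minimal sketch of the routing rule such a proxy needs, assuming the server listens on port 3000 and deliveries arrive as `POST`. `upstreamFor` is a hypothetical name:

```typescript
const WEBHOOK_PATH = "/webhooks/sentry";
const UPSTREAM = "http://127.0.0.1:3000"; // assumes the default loopback bind

// Hypothetical rule: returns the URL to forward to, or null to answer 404.
// The exact match rejects `/`, subpaths, and `..` segments.
function upstreamFor(method: string, target: string): string | null {
  const path = target.split("?")[0];
  if (method !== "POST" || path !== WEBHOOK_PATH) return null;
  return UPSTREAM + WEBHOOK_PATH;
}
```

Forward the body and headers unchanged so the signature check still sees what Sentry signed.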

## Files

| File | Purpose |
|---|---|
| `start.sh` | Installs or updates the Claude Code Sentry plugin, then launches the guided setup |
| `.claude/settings.json` | Enables the plugin at project scope |
| `agents/issue-fixer/` | The agent, environment, and vault definitions `ant apply` keeps in sync |
| `agents/setup.sh` | `ant apply`, then `npm run sentry-login` if the vault has no Sentry credential |
| `src/app.ts` | The webhook route: signature check, filtering, 202 |
| `src/fixer.ts` | One session per issue, the event loop, the `open_pull_request` handler, startup checks |
| `src/github.ts` | Base branch ruleset check, pull request creation |
| `src/sentry.ts` | Webhook signature and payload parsing |
| `src/sentry-login.ts` | MCP OAuth (discovery, dynamic registration, PKCE) into an `mcp_oauth` vault credential, then a validation probe |
| `demo-app/` | The buggy checkout service, instrumented with `@sentry/node` |
| `CLAUDE.md` | Full setup walkthrough, debugging table, extensions |
